# Regulatory Counsel Plugin

Watches regulatory feeds, diffs new regulations against your policy library, and surfaces gaps. Learns your materiality threshold so it doesn't alert on every commissioner's speech. Wired for the Federal Register API, direct regulator feeds, and CourtListener.

**Every output is a draft for attorney review (cited, flagged, and gated), not a legal conclusion.** The plugin does the work: reads the documents, applies your playbook, finds the issues, drafts the memo. A lawyer reviews, verifies, and decides. Citations are tagged by source so you know which ones came from a research tool and which ones need checking. Privilege markers are applied conservatively so privilege isn't waived by accident. Consequential actions (filing, sending, executing) are gated behind explicit confirmation.

## Who this is for

| Role | Primary workflows |
|---|---|
| **Compliance / regulatory counsel** | Watchlist maintenance, gap triage, policy update coordination |
| **Privacy / product counsel** | Receives filtered alerts relevant to their area |
| **GC** | Escalation recipient for material gaps with deadlines |

## First run: cold-start

The cold-start interview asks which regulators you watch, connects your policy document folder, and learns what "material" means to you. It then builds a watchlist and indexes your policy library.

```
/regulatory-legal:cold-start-interview
```

## Skills

| Skill | What it does |
|---|---|
| `/regulatory-legal:cold-start-interview` | Cold-start: watchlist + policy index + materiality threshold |
| `/regulatory-legal:reg-feed-watcher` | Check feeds now, report what's new |
| `/regulatory-legal:policy-diff [reg]` | Diff a specific regulatory change against the policy library |
| `/regulatory-legal:gaps` | Track open gaps: what's been flagged and not yet closed |
| `/regulatory-legal:comments` | Review open comment periods on notices of proposed rulemaking (NPRMs), log decisions, track deadlines |
| `/regulatory-legal:policy-redraft` | Propose a marked-up policy redraft that closes a gap; a first draft for internal review, not a direct edit to source documents |
| `/regulatory-legal:matter-workspace` | Manage matter workspaces (multi-client private practice only): new, list, switch, close, none |
| **gap-surfacer** *(reference)* | Shared gap- and comment-tracker framework loaded by `/regulatory-legal:gaps` and `/regulatory-legal:comments` |
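
To make the deadline tracking in `/regulatory-legal:comments` concrete, here is a minimal sketch of the question it helps answer: which open comment periods still need a decision soon? The 14-day window and the decision values come from the skill's tracker; the `CommentPeriod` fields, the `needs_decision` helper, and the docket names are for illustration, not the plugin's tracker schema.

```python
from dataclasses import dataclass
from datetime import date


@dataclass
class CommentPeriod:
    # Hypothetical fields; the plugin's tracker may store different ones.
    docket: str
    closes_on: date
    decision: str = "undecided"  # or "filing", "not-filing", "waived"


def needs_decision(periods, today, window_days=14):  # tracker's "<14 days" view
    """Return undecided periods closing within the window, soonest first."""
    due = [
        p for p in periods
        if p.decision == "undecided" and 0 <= (p.closes_on - today).days < window_days
    ]
    return sorted(due, key=lambda p: p.closes_on)


# Made-up dockets for illustration.
tracker = [
    CommentPeriod("DOCKET-A", date(2025, 3, 12)),
    CommentPeriod("DOCKET-B", date(2025, 3, 10), decision="not-filing"),
    CommentPeriod("DOCKET-C", date(2025, 3, 5)),
    CommentPeriod("DOCKET-D", date(2025, 6, 1)),
]
urgent = [p.docket for p in needs_decision(tracker, date(2025, 3, 1))]
print(urgent)  # ['DOCKET-C', 'DOCKET-A']
```

In this sketch, logging a decision (even "not-filing") is what takes an item off the list.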

## Interactive skills vs. scheduled agents

The skills above run when you invoke them, while you're working a matter. The agent below runs on a schedule and catches what moves while you're not looking:

| Agent | What it watches | Default cadence |
|---|---|---|
| **reg-change-monitor** | Regulatory feeds; filters by the materiality threshold learned at cold-start and posts a digest of the items that clear it | Weekly (daily if the regulatory environment is active) |
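
A minimal sketch of how a watchlist and a materiality threshold can combine to produce a digest. The plugin learns your threshold in the cold-start interview and records it as three tiers (always material, review-worthy, FYI); the item fields and `build_digest` helper here are a simplified stand-in for illustration.

```python
# Tier per document type, following the practice-profile template.
TIERS = {
    "final_rule": "always material",
    "proposed_rule": "review-worthy",
    "guidance": "review-worthy",
    "speech": "FYI",
}
ORDER = ["always material", "review-worthy", "FYI"]


def build_digest(items, watchlist):
    """Keep watched-regulator items above the FYI tier, most material first."""
    def tier(item):
        # Unknown types count as review-worthy, so they surface instead of vanishing.
        return TIERS.get(item["type"], "review-worthy")

    kept = [i for i in items if i["agency"] in watchlist and tier(i) != "FYI"]
    return sorted(kept, key=lambda i: ORDER.index(tier(i)))


# Made-up feed items for illustration.
feed = [
    {"agency": "FTC", "type": "speech", "title": "Commissioner remarks"},
    {"agency": "FTC", "type": "proposed_rule", "title": "Example NPRM"},
    {"agency": "FTC", "type": "final_rule", "title": "Example final rule"},
    {"agency": "EPA", "type": "final_rule", "title": "Off-watchlist rule"},
]
digest = [i["title"] for i in build_digest(feed, {"FTC"})]
print(digest)  # ['Example final rule', 'Example NPRM']
```

Defaulting unrecognized types to "include" accepts a little extra noise in exchange for not silently dropping something material.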

## Connectors and citation verification

**Connect a research tool first: the citation guardrails depend on it.** Without one, every cite is tagged `[verify]` and the reviewer note above each deliverable records that sources weren't verified. The plugin works either way; it just does more of the verification for you when a research tool is connected.

The legal research connectors determine whether a citation arrives verified or still needs checking. A citation retrieved through a connected research tool is tagged with its source and can be traced back to it. A citation from the model's knowledge or from web search is tagged `[verify]` or `[verify-pinpoint]` and should be checked against a primary source before anyone relies on it. This tiering directs your verification time to the citations that need it.
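
The tiering can be sketched as a small decision rule. The source tag and the `[verify]` tag come from the description above; the `tag_citation` helper is for illustration.

```python
def tag_citation(cite, origin, connected_tools):
    """Append a provenance tag to a citation (hypothetical helper)."""
    if origin in connected_tools:
        # Retrieved through a connected research tool: tagged with its source.
        return f"{cite} [{origin}]"
    # Model knowledge or web search: needs a check against a primary source.
    return f"{cite} [verify]"


tools = {"CourtListener"}
print(tag_citation("Case A", "CourtListener", tools))  # Case A [CourtListener]
print(tag_citation("Case B", "web search", tools))     # Case B [verify]
print(tag_citation("Case C", "model", tools))
# Case C [verify]
```

With an empty `connected_tools` set, no cite can receive a source tag, so every one is tagged `[verify]`.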

## Integrations

Ships with these general-purpose connectors in `.mcp.json`:

- **Slack**: search messages, read channels, find discussions
- **Google Drive**: search, read, and fetch documents

Additional regulatory feed connectors can be added when partner URLs are available. Direct regulator RSS feeds and email serve as the fallback.
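
To spot-check a feed yourself, here is a minimal sketch of querying the public Federal Register API for an agency's recent proposed rules. This is not the plugin's own request; the helper names, example agency, and start date are assumptions, and the query parameters should be confirmed against the API's current documentation.

```python
import json
from urllib.parse import urlencode
from urllib.request import urlopen

BASE_URL = "https://www.federalregister.gov/api/v1/documents.json"


def proposed_rules_url(agency_slug, since):
    """Build a search URL for proposed rules published on or after `since` (YYYY-MM-DD)."""
    # Parameter names are assumed from the public API docs; confirm before relying on them.
    params = [
        ("conditions[agencies][]", agency_slug),
        ("conditions[type][]", "PRORULE"),  # proposed rules
        ("conditions[publication_date][gte]", since),
        ("order", "newest"),
        ("fields[]", "title"),
        ("fields[]", "html_url"),
        ("fields[]", "comments_close_on"),
    ]
    return f"{BASE_URL}?{urlencode(params)}"


def fetch_results(url):
    """Fetch the first page of results (needs network access)."""
    with urlopen(url, timeout=30) as response:
        # Fall back to an empty list if the response carries no results.
        return json.load(response).get("results", [])


# Example agency and date, chosen for illustration.
url = proposed_rules_url("federal-trade-commission", "2025-01-01")
print(url)
```

Pass `url` to `fetch_results` to retrieve the documents. A list of tuples is used instead of a dict because `fields[]` repeats.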

## Prerequisites

Owner notifications (gap assignments, due-date reminders, NPRM alerts) require a Slack MCP server in your environment. Without one, the gap tracker and comment tracker still work — notifications just won't post, and the skills will flag ungated items in the status report instead.
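
A minimal sketch of that fallback, assuming a hypothetical `post` callable stands in for the Slack MCP server and is `None` when no server is available. The item fields and message wording are also assumptions.

```python
def notify_owners(items, post=None):
    """Post each notification, or return status-report lines if posting isn't available."""
    report_lines = []
    for item in items:
        message = f"{item['owner']}: {item['title']} (due {item['due']})"
        if post is None:
            # No Slack server: surface the item in the status report instead.
            report_lines.append(f"Not notified: {message}")
        else:
            post(message)  # hypothetical stand-in for a Slack MCP call
    return report_lines


# Made-up gap for illustration.
gaps = [{"owner": "privacy", "title": "Update retention policy", "due": "2025-04-01"}]
print(notify_owners(gaps))
# ['Not notified: privacy: Update retention policy (due 2025-04-01)']
```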

## How it learns

Your practice profile at `~/.claude/plugins/config/claude-for-legal/regulatory-legal/CLAUDE.md` improves as you use the plugin. Skills tell you when an output used a default you should tune. The `reg-change-monitor` agent watches the regulatory feeds and flags changes against your policy library. To update the profile, re-run setup, edit the file directly, or tell a skill to record a new position.

## Notes

- Materiality filtering is the core value. Everything is "technically a regulatory change"; the plugin learns which changes actually matter to your practice.
- Policy diff compares against indexed policies. If the policy library isn't connected, diffs run against what you paste.
- This is the automated version of privacy-legal's `reg-gap-analysis`. Pair them: this one watches, that one deep-dives.
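
The policy-diff input rule in the notes above (indexed library if connected, pasted text otherwise) can be sketched as follows. The gap check here is plain keyword matching, swapped in only to keep the example runnable; the helper names, requirements, and policy text are assumptions, not how the plugin compares documents.

```python
def select_policies(index, pasted):
    """Use the indexed library when connected (not None), else the pasted text."""
    return index if index is not None else {"pasted": pasted}


def find_gaps(requirements, policies):
    """Return requirements that no single policy covers."""
    texts = [text.lower() for text in policies.values()]
    # Keyword matching is an illustrative stand-in for real legal analysis.
    return [
        name for name, terms in requirements.items()
        if not any(all(term.lower() in text for term in terms) for text in texts)
    ]


# Made-up requirements and policy text.
requirements = {"breach notice": ["notify", "breach"], "retention": ["retain"]}
policies = select_policies(None, "We notify customers after a breach.")
print(find_gaps(requirements, policies))  # ['retention']
```

A diff against pasted text sees only that text, so it may report a gap that another policy in your library already covers.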

## Configuration

Your configuration is stored at `~/.claude/plugins/config/claude-for-legal/regulatory-legal/CLAUDE.md` and survives plugin updates, so you don't need to re-run setup after updating.
